---
name: pptx
description: "Use this skill any time a .pptx or .potx file is involved in any way — as input, output, or both. This includes: creating slide decks, pitch decks, or presentations; reading, parsing, or extracting text from any .pptx or .potx file (even if the extracted content will be used elsewhere, like in an email or summary); editing, modifying, or updating existing presentations; combining or splitting slide files; working with templates (.potx), layouts, speaker notes, or comments. Trigger whenever the user mentions \"deck,\" \"slides,\" \"presentation,\" or references a .pptx or .potx filename, regardless of what they plan to do with the content afterward. If a .pptx or .potx file needs to be opened, created, or touched, use this skill."
license: Complete terms in LICENSE.txt
---

# PPTX creation, editing, and analysis

A `.pptx` is a ZIP archive of XML files. Choose your approach by task:

| Task | Approach |
|---|---|
| **Create** a new deck | Write a `pptxgenjs` script — see gotchas below — and build it as a [structured deck](#structured-decks) unless the user asks for a quick throwaway |
| **Edit** an existing deck, or build from a template | unpack → edit `ppt/slides/slideN.xml` → zip |
| **Read** content | `python scripts/slide_text.py deck.pptx` (one block per slide under `<!-- Slide number: N -->` markers); visual grid: `python scripts/thumbnail.py deck.pptx` |

## Scripts

Paths are relative to this skill's directory. Everything else is plain Python, `node`, or shell.

| Script | What it does |
|---|---|
| `scripts/slide_text.py deck.pptx` | Every slide's title, text, tables, chart data (scatter and bubble charts: series names only), picture alt text and speaker notes, as markdown. Reads `.potx` too |
| `scripts/thumbnail.py deck.pptx [prefix]` | Labeled grid of every slide, for picking template layouts. `.pptx` only. Pass `prefix`: it defaults to `thumbnails`, which overwrites the grids of any other deck thumbnailed in the same directory |
| `scripts/add_slide.py unpacked/ slide2.xml [--after slideN.xml]` | Duplicate a slide (or a `slideLayoutN.xml`) with all the package bookkeeping. Also takes a `.pptx` directly with `-o out.pptx` |
| `scripts/clean.py unpacked/` | Delete slides, media, and rels no longer referenced. Run **after** `<p:sldIdLst>` is final |
| `scripts/apply_theme.js` | Node module: `const { applyTheme } = require("<this skill's directory>/scripts/apply_theme.js")`. `await applyTheme("deck.pptx", THEME)` after `pres.writeFile()` writes `THEME`'s colors and name (escaped for XML) into the deck's theme, for [structured decks](#structured-decks). Also a CLI: `node scripts/apply_theme.js deck.pptx theme.json` |
| `scripts/office/validate.py deck.pptx [--original src.pptx]` | Schema, relationship, content-type, chart and slide checks; each failure names its fix. Pass `--original` for any template-derived deck — it baselines the schema checks against the template, so the template's own XSD errors don't read as yours |
| `scripts/office/soffice.py --headless --convert-to pdf deck.pptx` | LibreOffice wrapper — bare `soffice` hangs in this sandbox |

## Creating with pptxgenjs — gotchas

`pptxgenjs` is preinstalled, so do not run `npm install` first; write the script and `require('pptxgenjs')` directly. Run `npm install pptxgenjs` only if that require fails. This section assumes you know the API and lists only its footguns:

- **Set `pres.layout` before adding slides.** The default canvas is `LAYOUT_16x9` = **10" × 5.625"**, not 13.3" wide. Coordinates past the edge are written, not clamped — the shape just isn't on the slide. (`LAYOUT_WIDE` is 13.3" × 7.5".)
- **Hex colors: never `#`, never 8 digits.** `color: "FF0000"`. Both `"#FF0000"` and alpha baked into the hex (`"00000020"`) **corrupt the file**. For translucency: `transparency: 0-100` on fills and images, `opacity: 0.0-1.0` on shadows — each is silently ignored on the other.
- **pptxgenjs mutates option objects in place** (converts values to EMU on first use). Never share one `shadow`/options object across two `add*` calls — build a fresh object each time.
- **Shadow `offset` must be ≥ 0** — a negative offset corrupts the file. To cast a shadow upward, use `angle: 270` with a positive offset.
- **`letterSpacing` is silently ignored** — the real option is `charSpacing`.
- **Lists:** `bullet: true` on each item, never a literal `•` (renders double bullets). Set `breakLine: true` on every array item except the last. Space bulleted paragraphs with `paraSpaceAfter`, not `lineSpacing` (huge gaps).
- **One `new pptxgen()` per output file** — never reuse an instance.
- **`rectRadius` only works on `ROUNDED_RECTANGLE`**, not `RECTANGLE`.
- **Gradient fills aren't supported** — use a gradient image as the background instead.
- **Every `addText` call without a `placeholder` needs `isTextBox: true`** — without it the shape lacks `txBox="1"`, so screen readers announce the text as a "graphic" instead of a text box. No visual change.
- **Text boxes have built-in internal padding** — set `margin: 0` whenever text must align with a shape, line, or icon at the same x.
- **Speaker notes go in `slide.addNotes("...")`** (plain text, once per slide), never in a text box on the slide.
- **Keep charts native.** Use `addChart()` for everything PowerPoint can chart (pass an array of `{type, data, options}` for combos). For PowerPoint-native features the library doesn't expose (trendlines, error bars), compute the extra series yourself or post-process the generated OOXML — do not fall back to a rendered image. Only chart types PowerPoint has no native form for (Sankey, network, chord) go in as images.
- **Default charts render bare** — no title, no data labels, dated palette. Set `showTitle` + `title`, `showValue: true` + `dataLabelPosition`, `chartColors: [...]` from your palette, and quiet the frame (`catAxisLabelColor`/`valAxisLabelColor`, `valGridLine: { color, size }`, `catGridLine: { style: "none" }`, `showLegend: false` for a single series).
- **On a stacked bar or column chart, `dataLabelPosition` must be `ctr`, `inEnd`, or `inBase`.** `outEnd` **corrupts the file**.
- **A combo series using `secondaryValAxis`/`secondaryCatAxis` needs both `valAxes` and `catAxes` on the chart options, two entries each.** Without them pptxgenjs writes axis *ids* it never declares, and PowerPoint **discards that chart** and reports the file as corrupt. Supplying only `valAxes` is not enough.
- **After `writeFile()`, run `python scripts/office/validate.py deck.pptx`.** It reports many of the chart and slide-XML faults PowerPoint refuses or repairs, the two above among them, and names the fix for each. Fix them in your generator, not by hand-editing the packed XML.
- **Never reorder the children of `<p:presentation>`.** pptxgenjs writes `<p:notesMasterIdLst>` right after `<p:sldIdLst>` and points both masters at one theme part. PowerPoint reads that happily — move the element and the same deck becomes unopenable.
- **Icons:** render `react-icons` to SVG (`ReactDOMServer.renderToStaticMarkup`), rasterize with `sharp` at ≥256px, and insert via `addImage({ data: "image/png;base64," + buf.toString("base64") })` — the `image/png;base64,` prefix is required (`react-icons`, `react`, `react-dom`, and `sharp` are preinstalled — `npm install react-icons react react-dom sharp` only if a require fails).
- **`defineSlideMaster()` creates a slide *layout*, not a master** — one `slideLayoutN.xml` per call, under a single master you cannot change. Call them layouts when talking to the user.
- **`pres.company` and a `defineSlideMaster()` `title` are written into the XML unescaped** — an `&` in either (`"Harrow & Sons"`) leaves `docProps/app.xml` or the layout unparseable, and `validate.py` fails. Write `&amp;` there, and in the matching `masterName`. `title`, `subject`, `author`, section titles, `objectName`, notes and slide text are escaped for you.
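
Several of these gotchas can be handled once in small helpers instead of at every call site. A minimal sketch follows; the helper names (`hex`, `cardShadow`, `bulletRuns`, `escapeXml`, `addCombo`) and all sizes, positions and colors are hypothetical, not part of pptxgenjs.

```javascript
// Hypothetical helpers: the names and numeric values are illustrative assumptions.

// Reject "#" prefixes and 8-digit (alpha) colors before they reach the file.
function hex(color) {
  if (!/^[0-9A-Fa-f]{6}$/.test(color)) {
    throw new Error(`not a 6-digit hex color: ${color}`);
  }
  return color;
}

// Return a new object on every call, since pptxgenjs mutates what it is given.
// The offset stays positive; direction comes from the angle.
function cardShadow({ upward = false } = {}) {
  return {
    type: "outer", color: hex("000000"), opacity: 0.2,
    blur: 6, offset: 3, angle: upward ? 270 : 90,
  };
}

// One bulleted run per item, with breakLine on every item except the last.
function bulletRuns(items) {
  return items.map((text, i) => ({
    text,
    options: { bullet: true, paraSpaceAfter: 6, breakLine: i < items.length - 1 },
  }));
}

// For pres.company and layout titles; reuse the same result as masterName.
function escapeXml(s) {
  return s.replace(/&/g, "&amp;").replace(/</g, "&lt;")
    .replace(/>/g, "&gt;").replace(/"/g, "&quot;");
}

// Columns on the primary axes, a line on the secondary axes.
function addCombo(pres, slide, labels, bars, line) {
  const series = (s) => [{ name: s.name, labels: [...labels], values: s.values }];
  const types = [
    {
      type: pres.ChartType.bar, data: series(bars),
      options: { barDir: "col", chartColors: [hex("1E2761")] },
    },
    {
      type: pres.ChartType.line, data: series(line),
      options: { secondaryValAxis: true, secondaryCatAxis: true, chartColors: [hex("F96167")] },
    },
  ];
  slide.addChart(types, {
    x: 0.5, y: 1.3, w: 9, h: 3.8,
    // Two entries each, so every axis id the chart references is declared.
    valAxes: [
      { showValAxisTitle: true, valAxisTitle: bars.name },
      { showValAxisTitle: true, valAxisTitle: line.name, valGridLine: { style: "none" } },
    ],
    catAxes: [{}, { catAxisHidden: true }],
  });
}
```

Typical use: `slide.addText(bulletRuns(["First", "Second"]), { x: 0.5, y: 1.5, w: 9, h: 2, isTextBox: true })`, and `shadow: cardShadow()` inside each shape's own options.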

### Structured decks

A deck built on a theme, layouts, placeholders and sections can be restyled in one place and edited in PowerPoint without fighting it. Build every new deck this way unless the user asks for a quick throwaway.

1. **Theme first:** `const THEME = { name, headFontFace, bodyFontFace, colors: { dk1, lt1, dk2, lt2, accent1 … accent6, hlink, folHlink } }`, colors in hex. `pres.theme` takes the two fonts and nothing else. After that, do not name a font anywhere: titles get the heading font and other text gets the body font. The exception is chart text, which is hard-coded Arial: give its `*FontFace` options `"+mn-lt"` (theme body font; `"+mj-lt"` is the heading font).
2. **`const C = pres.SchemeColor` for every color:** `C.text1`/`C.text2` are `dk1`/`dk2`, `C.background1`/`C.background2` are `lt1`/`lt2`. A few options take hex only, so read their values from `THEME`: `valGridLine.color`, `catGridLine.color`, `shadow.color`, and, on a one-series bar chart, `invertedColors` or more than one `chartColors`. A scheme color in one of these is written as `<a:srgbClr val="bg2"/>` without complaint. Being hex, these values will not follow a later change of theme.
3. **Sections:** `pres.addSection({ title })` just before that section's first slide, then `sectionTitle` on every `addSlide`. A slide without one — or, when sections are all declared up front, a table's auto-paged continuation slides — lands in a stray "Default-N" section.
4. **One layout per slide frame** (`defineSlideMaster()`): title, section divider, title only, chart + commentary, table; dark and light variants if the design alternates. Text regions are named placeholders carrying position, size, weight and `color` — chart, image and table placeholders need a `color` too, or prompt text and arrays of runs come out hard-coded `000000`. Footer text, logo and `slideNumber` go on the layout, never on a slide.
5. **Fill by name:** `addSlide({ masterName, sectionTitle })`, then `addText("…", { placeholder: "title" })` with no position, size or color. The placeholder's own options win, and any option it doesn't set (italic, `align`, `fontFace`) still applies; style one run with `[{ text, options }]`. A misspelled `placeholder` or `masterName` fails silently (a stray text box at 0,0, or the blank layout, respectively). Only `title`, `body` and `chart` placeholders fill by name alone:
   - `addImage({ placeholder })` takes the placeholder's x and y but not its size (you get a 1" × 1" picture), so pass `w`/`h` too.
   - `addTable({ placeholder })` takes its x and y only, so always pass `w`. When the table auto-pages, it ignores the placeholder and runs off the slide: also pass `x`, `y` and `autoPageSlideStartY` (same as `y`, or continuation pages are laid out from the top margin), give the layout a `margin` whose bottom clears the footer, and fill the continuation slides' titles through `slide.newAutoPagedSlides`.
6. **A slide layout is only the frame, not the composition that [Design Ideas](#design-ideas) calls a "layout".** Cards, icons, stat callouts and images are still composed slide by slide on top of it, in scheme colors, each with an `objectName`. Every Design Idea applies, and most content slides sit on the title-only layout.
7. **Write, then apply the theme:** `await pres.writeFile({ fileName: "deck.pptx" })`, then `await applyTheme("deck.pptx", THEME)`. pptxgenjs cannot write theme colors: until `applyTheme` runs, scheme colors resolve to Office's stock palette. On a scheme color in a hex-only option, `applyTheme` throws and changes nothing; fix what it names and rebuild.
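
The steps above can be sketched as a one-slide deck. The function name `buildDeck`, the theme values, the layout and section titles, the coordinates and the slide text are all hypothetical; `pptxgen` and `applyTheme` are passed in as arguments so the sketch does not hard-code this skill's path.

```javascript
// Hypothetical theme: every name, font and color here is an illustrative assumption.
const THEME = {
  name: "Example Theme",
  headFontFace: "Cambria",
  bodyFontFace: "Calibri",
  colors: {
    dk1: "212121", lt1: "FFFFFF", dk2: "1E2761", lt2: "F2F2F2",
    accent1: "1E2761", accent2: "F96167", accent3: "028090",
    accent4: "97BC62", accent5: "B85042", accent6: "50808E",
    hlink: "065A82", folHlink: "6D2E46",
  },
};

async function buildDeck(pptxgen, applyTheme, fileName) {
  const pres = new pptxgen();
  pres.layout = "LAYOUT_WIDE"; // set before any slide is added
  pres.theme = { headFontFace: THEME.headFontFace, bodyFontFace: THEME.bodyFontFace };
  const C = pres.SchemeColor;

  // The frame: a named title placeholder and the slide number live on the layout.
  pres.defineSlideMaster({
    title: "Title Only",
    background: { color: C.background1 },
    objects: [{
      placeholder: {
        options: {
          name: "title", type: "title", x: 0.5, y: 0.5, w: 12.33, h: 0.9,
          fontSize: 36, bold: true, color: C.text2, margin: 0,
        },
        text: "Slide title",
      },
    }],
    slideNumber: { x: 12.2, y: 6.7, w: 0.6, h: 0.3, fontSize: 10, color: C.text1 },
  });

  // Declare the section just before its first slide.
  pres.addSection({ title: "Results" });
  const slide = pres.addSlide({ masterName: "Title Only", sectionTitle: "Results" });
  slide.addText("Example headline", { placeholder: "title" }); // no position, size or color

  // Per-slide composition on top of the frame, in a scheme color.
  slide.addText("42%", {
    x: 0.5, y: 2, w: 4, h: 1.2, fontSize: 66, bold: true, color: C.accent1,
    margin: 0, isTextBox: true, objectName: "Stat callout",
  });
  slide.addNotes("Example speaker notes.");

  await pres.writeFile({ fileName });
  await applyTheme(fileName, THEME); // must run after the file exists
}
```

Call it as `buildDeck(require("pptxgenjs"), require("<this skill's directory>/scripts/apply_theme.js").applyTheme, "deck.pptx")`, then run `validate.py` on the result.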

## Editing existing decks and templates

Pick layouts first: `python scripts/thumbnail.py template.pptx template-thumbs` writes a labeled grid of every slide and prints the file(s) it created: `template-thumbs.jpg`, split into `template-thumbs-N.jpg` past 12 slides. **Always pass that second argument, named after the deck.** It defaults to `thumbnails`, so two decks thumbnailed in one directory silently overwrite each other's grids, and the first deck's are simply gone.

The grid is for template analysis only; visual QA needs the full-resolution renders from [Converting to Images](#converting-to-images). The script accepts only `.pptx`, so copy a `.potx` to a `.pptx` name first. Use the grid with `slide_text.py` to map each content section onto a template slide, and vary the layouts: don't put every section on the same title-and-bullets slide.

```bash
python3 -c "import sys,zipfile; zipfile.ZipFile(sys.argv[1]).extractall('unpacked')" deck.pptx
python scripts/add_slide.py unpacked/ slide2.xml --after slide2.xml   # duplicate a slide (or slideLayoutN.xml); prints the new slide's path
# reorder / delete slides = edit <p:sldIdLst> in ppt/presentation.xml
python scripts/clean.py unpacked/                                     # after deletions: removes orphaned slides, media, rels
# edit slide content in ppt/slides/slideN.xml
(cd unpacked && rm -f ../out.pptx && zip -XrDy ../out.pptx .)         # zip from INSIDE the dir; rm first or deleted parts survive
python scripts/office/validate.py out.pptx --original deck.pptx
```
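
The reorder/delete step is the only structural one above without a script. A minimal sketch of it, assuming each `<p:sldId>` is a self-closing element; the names `reorderSlides` and `reorderFile` are hypothetical. It edits the text of `<p:sldIdLst>` in place, so nothing else in `<p:presentation>` moves.

```javascript
const fs = require("fs");

// Hypothetical helper. `order` lists the current 1-based positions to keep, in their new order.
// Assumption: every <p:sldId .../> is self-closing.
function reorderSlides(xml, order) {
  if (new Set(order).size !== order.length) {
    throw new Error("repeated position; duplicate slides with add_slide.py instead");
  }
  return xml.replace(/<p:sldIdLst>([\s\S]*?)<\/p:sldIdLst>/, (_, inner) => {
    const ids = inner.match(/<p:sldId\b[^>]*\/>/g) ?? [];
    const kept = order.map((n) => {
      if (!ids[n - 1]) throw new Error(`no slide at position ${n}`);
      return ids[n - 1];
    });
    return `<p:sldIdLst>${kept.join("")}</p:sldIdLst>`;
  });
}

// Hypothetical wrapper: rewrite presentation.xml on disk.
function reorderFile(path, order) {
  fs.writeFileSync(path, reorderSlides(fs.readFileSync(path, "utf8"), order));
}
```

For a three-slide deck, `reorderFile("unpacked/ppt/presentation.xml", [3, 1])` moves slide 3 to the front and drops slide 2; run `clean.py` afterward. A deck with sections lists its slide ids a second time in the `p14:sectionLst` extension, which this sketch leaves untouched.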

- **Do all structural work — add, delete, reorder — before editing any slide's content.** `add_slide.py` copies a slide file verbatim, so duplicating after you edit clones the edited content; and `clean.py` deletes any slide missing from `<p:sldIdLst>`, including one you just wrote.
- **Never copy a slide file by hand** — `add_slide.py` does every registration a new slide needs and reports what it made (`Created ppt/slides/slide17.xml from slide2.xml`). It also works directly on a file: `add_slide.py deck.pptx slide2.xml -o out.pptx` — **pass `-o`, or it rewrites the input deck in place.** A duplicated slide still *references* its source's chart/SmartArt/embedded-object parts rather than cloning them, so editing one slide's chart changes the other's.
- **If you use `python-pptx`**, there are three things it won't do: duplicate a slide (its only entry point is `add_slide(layout)`), preserve formatting through `text_frame.text = "..."` (that collapses the paragraph to a single unstyled run; assign `run.text` instead), or read the SVG/EMF most template art uses (`add_picture` raises `UnidentifiedImageError`).
- Legacy `.ppt` must be converted first: `python scripts/office/soffice.py --headless --convert-to pptx file.ppt`. `.potx` templates unpack and pack identically — keep the `.potx` extension on the output.
- To reuse a template icon or image, duplicate a slide or layout that already contains it.

When filling in a template:

- If you script an XML transform, parse with `defusedxml.minidom` — round-tripping OOXML through `xml.etree.ElementTree` rewrites namespace prefixes and corrupts the deck.
- **Template slots ≠ source items.** If the template shows 4 team members and you have 3, delete the 4th member's entire group (image + text boxes), not just its text — then check for orphaned visuals in QA.
- One `<a:p>` per list item — never concatenate items into a single paragraph. Copy the sibling `<a:pPr>` to preserve spacing, and put `b="1"` on the `<a:rPr>` of titles, section headers, and inline labels (`Status:`, `Owner:`).
- Let bullets inherit from the layout; only add `<a:buChar>`, `<a:buAutoNum>` (numbered), or `<a:buNone>` to override — never a literal `•` in the text.
- Text with leading or trailing spaces needs `xml:space="preserve"` on its `<a:t>`.
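
The paragraph rules above can be sketched as a small string builder. The helper names (`escapeText`, `run`, `paragraphs`), the `{ label, text }` item shape and `lang="en-US"` are hypothetical; `pPr` stands for the `<a:pPr>` copied from a sibling paragraph.

```javascript
// Hypothetical helpers for building the <a:p> elements of a text body.
const escapeText = (s) =>
  s.replace(/&/g, "&amp;").replace(/</g, "&lt;").replace(/>/g, "&gt;");

// One run; bold when asked, whitespace-preserving when the text starts or ends with a space.
function run(text, bold = false) {
  const space = /^\s|\s$/.test(text) ? ' xml:space="preserve"' : "";
  const b = bold ? ' b="1"' : "";
  // Assumption: English text; match the template's own lang value in practice.
  return `<a:r><a:rPr lang="en-US"${b}/><a:t${space}>${escapeText(text)}</a:t></a:r>`;
}

// One <a:p> per item. No bullet element is written, so bullets inherit from the layout.
function paragraphs(pPr, items) {
  return items
    .map(({ label, text }) => `<a:p>${pPr}${label ? run(`${label} `, true) : ""}${run(text)}</a:p>`)
    .join("");
}
```

For example, `paragraphs(pPr, [{ label: "Owner:", text: "R&D" }, { text: "Done" }])` yields two paragraphs, the first with a bold `Owner:` run followed by a regular run.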

## Deck content and flow

- **One message per slide.** A deck goes theme by theme, message by message.
- **A common structure is the pyramid:** the main message up front, an executive summary that previews the sections, the sections themselves, then a conclusion, usually with next steps that act on the findings.
- **Match the structure to the size of the deck.** A short deck might not need an introduction and a conclusion; a long deck might need dividers between topics.
- **Build toward what the deck is for:** a decision, consensus, a celebration, resolving a disagreement, or opening a discussion.
- **Build for how it will be used.** A live deck gets narration and possibly discussion; a pre-read has to carry the whole narrative itself. An executive audience in a live meeting needs few words and highly visual slides. Detailed, word-heavy slides are sometimes right for subject-matter experts or for a deck read offline. Analytical reports lean on charts and tables.
- **Size a live deck to the talk:** about 1.5 to 2 minutes per slide, with time left for questions if there will be any.
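
The pacing rule turns into a rough slide budget. A minimal sketch; the name `slideBudget` and the rounding choices are assumptions, so treat the result as a starting range rather than a target.

```javascript
// Hypothetical helper: slide counts that keep the pace at 1.5 to 2 minutes per slide.
function slideBudget(slotMinutes, questionMinutes = 0) {
  const talk = slotMinutes - questionMinutes;
  const min = Math.ceil(talk / 2); // slowest pace: 2 minutes per slide
  const max = Math.max(min, Math.floor(talk / 1.5)); // fastest pace: 1.5 minutes per slide
  return { min, max };
}
```

A 30-minute slot with 5 minutes of questions leaves 25 minutes of talk, or 13 to 16 slides.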

## Design Ideas

**Don't create boring slides.** Plain bullets on a white background won't impress anyone. Consider ideas from this list for each slide.

### Before Starting

- **Pick a bold, content-informed color palette**: The palette should feel designed for THIS topic. If swapping your colors into a completely different presentation would still "work," you haven't made specific enough choices.
- **Dominance over equality**: One color should dominate (60-70% of the visual weight), with 1-2 supporting tones and one sharp accent. Never give all colors equal weight.
- **Dark/light contrast**: Dark backgrounds for title + conclusion slides, light for content ("sandwich" structure). Or commit to dark throughout for a premium feel.
- **Commit to a visual motif**: Pick ONE distinctive element and repeat it — rounded image frames, icons in colored circles. Carry it across every slide. **Do not use a color bar or accent stripe as your motif** (see Avoid list).

### Color Palettes

Choose colors that match your topic — don't default to generic blue. Use these palettes as inspiration:

| Theme | Primary | Secondary | Accent |
|-------|---------|-----------|--------|
| **Midnight Executive** | `1E2761` (navy) | `CADCFC` (ice blue) | `FFFFFF` (white) |
| **Forest & Moss** | `2C5F2D` (forest) | `97BC62` (moss) | `F5F5F5` (cream) |
| **Coral Energy** | `F96167` (coral) | `F9E795` (gold) | `2F3C7E` (navy) |
| **Warm Terracotta** | `B85042` (terracotta) | `E7E8D1` (sand) | `A7BEAE` (sage) |
| **Ocean Gradient** | `065A82` (deep blue) | `1C7293` (teal) | `21295C` (midnight) |
| **Charcoal Minimal** | `36454F` (charcoal) | `F2F2F2` (off-white) | `212121` (black) |
| **Teal Trust** | `028090` (teal) | `00A896` (seafoam) | `02C39A` (mint) |
| **Berry & Cream** | `6D2E46` (berry) | `A26769` (dusty rose) | `ECE2D0` (cream) |
| **Sage Calm** | `84B59F` (sage) | `69A297` (eucalyptus) | `50808E` (slate) |
| **Cherry Bold** | `990011` (cherry) | `FCF6F5` (off-white) | `2F3C7E` (navy) |

### For Each Slide

**Every slide needs a visual element** — image, chart, icon, or shape. Text-only slides are forgettable.

**Layout options:**
- Two-column (text on the left, illustration on the right)
- Icon + text rows (icon in colored circle, bold header, description below)
- 2x2 or 2x3 grid (image on one side, grid of content blocks on the other)
- Half-bleed image (full left or right side) with content overlay

**Data display:**
- Large stat callouts (big numbers 60-72pt with small labels below)
- Comparison columns (before/after, pros/cons, side-by-side options)
- Timeline or process flow (numbered steps, arrows)

**Visual polish:**
- Icons in small colored circles next to section headers
- Italic accent text for key stats or taglines

### Typography

**Font names you write into the .pptx are rendered by the user's PowerPoint, not by this environment.** Your visual QA renders via LibreOffice, which substitutes fonts it doesn't have — and for some fonts the substitute has different widths, so your QA preview can show text overflow (or fit) that the real deck won't have. To keep your QA trustworthy:

- **Safe fonts** (render true-to-width in QA *and* ship with Office): **Arial, Calibri, Cambria, Times New Roman, Courier New, Bookman Old Style, Century Schoolbook**. Use these for body text and anything where fit matters.
- **Headers with personality at zero QA risk**: pair a safe-list serif header (Cambria, Bookman Old Style, Century Schoolbook) with a safe-list sans body (Calibri or Arial). You get visual contrast without giving up reliable overflow checks.
- **If the user asks for a font outside the safe list** (e.g. Georgia or Trebuchet MS): use it where the user asked, but size those containers with extra slack (~10%) and don't trust QA text-fit on those elements — the preview of that font is approximate. If the user hasn't specified, prefer safe-list fonts for body text.
- **QA-unreliable fonts** (substitute has different widths — overflow checks can be wrong): Georgia, Trebuchet MS, Impact, Arial Black, Garamond, Consolas, Palatino Linotype. Calibri Light substitution varies by environment; treat as QA-unreliable. Fine for titles/accents with slack; don't trust QA text-fit on these.
- **Never default to Aptos** — Office's post-2023 default has no metric-compatible substitute here *and* is missing from older Office installs, so it's unreliable on both ends.

| Element | Size |
|---------|------|
| Slide title | 36-44pt bold |
| Section header | 20-24pt bold |
| Body text | 14-16pt |
| Captions | 10-12pt muted |
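
The font list and the size table can be checked in the generator itself. A minimal sketch; the name `sizeTextBox` and the role keys are hypothetical, and applying the ~10% slack to both width and height is an assumption.

```javascript
const SAFE_FONTS = new Set([
  "Arial", "Calibri", "Cambria", "Times New Roman", "Courier New",
  "Bookman Old Style", "Century Schoolbook",
]);

// Lower bounds from the size table; the role keys are hypothetical names.
const MIN_PT = { title: 36, section: 20, body: 14, caption: 10 };

// Hypothetical helper: enforce the size floor and pad boxes whose preview is approximate.
function sizeTextBox(role, font, fontSize, w, h) {
  if (!(role in MIN_PT)) throw new Error(`unknown role: ${role}`);
  if (fontSize < MIN_PT[role]) {
    throw new Error(`${role} text below ${MIN_PT[role]}pt; cut words or split the slide`);
  }
  const trustPreview = SAFE_FONTS.has(font);
  const slack = trustPreview ? 1 : 1.1; // assumption: slack on both dimensions
  const round = (inches) => Math.round(inches * 100) / 100;
  return { w: round(w * slack), h: round(h * slack), trustPreview };
}
```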

### Spacing

- 0.5" minimum margins
- 0.3-0.5" between content blocks
- Leave breathing room; don't fill every inch
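
Computing positions from these numbers keeps gaps even across slides. A minimal sketch for equal-width columns; the name `columns` is hypothetical, and the defaults are the 0.5" margin and 0.3" gap listed above.

```javascript
// Hypothetical helper: x and w (inches) for n equal columns across the slide.
function columns(slideWidth, n, { margin = 0.5, gap = 0.3 } = {}) {
  const w = (slideWidth - 2 * margin - (n - 1) * gap) / n;
  const round = (inches) => Math.round(inches * 1000) / 1000; // trim float noise
  return Array.from({ length: n }, (_, i) => ({
    x: round(margin + i * (w + gap)),
    w: round(w),
  }));
}
```

On the default 10" canvas, `columns(10, 3)` gives three 2.8" columns at x = 0.5, 3.6 and 6.7.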

### Avoid (Common Mistakes)

- **Don't repeat the same layout** — vary columns, cards, and callouts across slides
- **Don't end a slide title with a period**
- **Don't let titles drift between slides of the same type** — content slides with the title at the top put it at the same position, font, size, and alignment on every slide; a different slide type (a section divider with the title mid-slide) can place it differently
- **Don't change how chart labels look from chart to chart** — axis and data labels use the same color, font, and size on every chart in the deck; vary one only where a chart needs it (a second axis, a highlighted series, a label sitting on a dark bar)
- **Don't center body text** — left-align paragraphs and lists; center only titles
- **Don't skimp on size contrast** — titles need 36pt+ to stand out from 14-16pt body
- **Don't default to blue** — pick colors that reflect the specific topic
- **Don't mix spacing randomly**: choose 0.3" or 0.5" gaps and use them consistently
- **Don't style one slide and leave the rest plain** — commit fully or keep it simple throughout
- **Don't create text-only slides** — add images, icons, charts, or visual elements; avoid plain title + bullets
- **Don't forget text box padding** — when aligning lines or shapes with text edges, set `margin: 0` on the text box or offset the shape to account for padding
- **Don't use low-contrast elements** — icons AND text need strong contrast against the background; avoid light text on light backgrounds or dark text on dark backgrounds
- **NEVER use accent lines under titles** — these are a hallmark of AI-generated slides; use whitespace or background color instead
- **NEVER add decorative color bars or accent stripes** — this includes: header/footer bars spanning the slide width, vertical sidebar stripes down one edge of the slide, thin accent stripes along one edge of a card or content block, and "single-side borders" on rectangles. These read as AI-generated filler. If you want to set a card apart, use a subtle background tint, a drop shadow, or an icon — not an edge stripe.
- **Don't default to cream/beige backgrounds** — when no background is specified, use white (`FFFFFF`) or the user's brand palette; avoid warm-neutral defaults like `F5F5DC`, `FAF0E6`, `FAEBD7`, `FFF8E1`
- **Don't ship text that overflows its shape** — if text doesn't fit, reduce font size, split across slides, or enlarge the container; never leave content cut off or spilling past bounds. **Don't shrink below the sizes in the Typography table** (body text 14pt, captions 10pt) in a deck you create — once you reach that floor, cut words, enlarge the container, or split the slide instead; when editing an existing deck or template, match its sizes
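
"Strong contrast" can be put to a number before rendering. This sketch borrows the WCAG 2 contrast-ratio formula, and its 4.5:1 level for normal text, as an assumed threshold; this skill does not mandate either, and the helper names are hypothetical.

```javascript
// WCAG 2 relative luminance of a 6-digit hex color (no "#").
function luminance(hex) {
  const [r, g, b] = [0, 2, 4].map((i) => {
    const c = parseInt(hex.slice(i, i + 2), 16) / 255;
    return c <= 0.04045 ? c / 12.92 : ((c + 0.055) / 1.055) ** 2.4; // sRGB to linear
  });
  return 0.2126 * r + 0.7152 * g + 0.0722 * b;
}

// Ratio from 1 (identical colors) to 21 (black on white); argument order does not matter.
function contrast(a, b) {
  const [hi, lo] = [luminance(a), luminance(b)].sort((x, y) => y - x);
  return (hi + 0.05) / (lo + 0.05);
}

// Assumption: 4.5:1 as the floor for text and icons.
const readable = (fg, bg) => contrast(fg, bg) >= 4.5;
```

With the palette table's values, navy `1E2761` on white passes, while gold `F9E795` on white does not.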

## QA (Required)

Your first render usually has a few real issues — overlaps, overflow, misalignment. Find and fix those, re-render only the slides you changed, and stop.

### Content QA (required)

```bash
python scripts/slide_text.py output.pptx
```

Check for missing content, typos, wrong order.

**When using templates, check for leftover placeholder text:**

```bash
python scripts/slide_text.py output.pptx | grep -iE "\bx{3,}\b|lorem|ipsum|\bTODO|\[insert|this.*(page|slide).*layout"
```

If grep returns results, fix them before declaring success.

### File QA (required)

```bash
python scripts/office/validate.py output.pptx                      # built from scratch
python scripts/office/validate.py output.pptx --original src.pptx  # built from a template
```

**If the deck came from a template, always pass `--original`.** A template may itself contain parts the XSD rejects, so a bare run can report failures you never caused, and a genuine regression can hide among them. `--original` baselines the schema and slide checks against the template, suppressing errors it already had. The structural checks (relationships, content types, charts) ignore `--original` and report template-inherited problems either way, so read those on their own merits.

pptxgenjs can emit chart XML that PowerPoint refuses to open but every other tool accepts: python-pptx opens those decks, LibreOffice renders them, and the XSD passes them. Every failure `validate.py` reports names its fix. Apply it in the generator and rebuild.

**A pass is not proof of a valid file:** `validate.py` does not catch everything PowerPoint repairs (a chart element repeated past its limit passes, for example). When you delete an animated shape from a template slide, delete the slide's `<p:timing>` element too (the slide's animations go with it), or PowerPoint offers to repair the deck.
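
A minimal sketch of that removal, done as a plain text cut so the rest of the slide XML is not re-serialized. The names `stripTiming` and `stripTimingFile` are hypothetical, and it assumes `<p:timing>` is a direct child of `<p:sld>` rather than wrapped in `mc:AlternateContent`.

```javascript
const fs = require("fs");

// Hypothetical helper: drop <p:timing/> or <p:timing>...</p:timing>.
// Assumption: the element is not wrapped in mc:AlternateContent.
function stripTiming(slideXml) {
  return slideXml.replace(/<p:timing\b(?:[^>]*\/>|[\s\S]*?<\/p:timing>)/g, "");
}

// Hypothetical wrapper: rewrite one unpacked slide on disk.
function stripTimingFile(path) {
  fs.writeFileSync(path, stripTiming(fs.readFileSync(path, "utf8")));
}
```

Run it on the unpacked slide, e.g. `stripTimingFile("unpacked/ppt/slides/slide2.xml")`, then zip and validate again.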

### Visual QA (required)

Convert the slides to images (see [Converting to Images](#converting-to-images)) and inspect every one. After staring at the generating code you tend to see what you expect rather than what rendered, so look at the images fresh (a subagent works well for this if you have one). User-visible defects to look for:

- **Text overflow or text cut off at a box or slide boundary — check this first.** It is the most common defect and always user-visible. (For a font the previewer renders unreliably per Typography, the preview is approximate: trust the ~10% slack you left, not its apparent fit.)
- Overlapping elements (text through shapes, lines through words, stacked elements)
- Source citations or footers colliding with content above
- Elements too close (< 0.3" gaps) or cards/sections nearly touching
- Uneven gaps (large empty area in one place, cramped in another)
- Insufficient margin from slide edges (< 0.5")
- Columns or similar elements not aligned consistently
- Low-contrast text (e.g., light gray text on cream-colored background)
- Template decoration mispositioned after text replacement — e.g., a title underline positioned for one line, but the replaced title wrapped to two
- Low-contrast icons (e.g., dark icons on dark backgrounds without a contrasting circle)
- Text boxes so narrow that the text wraps excessively
- Titles at different heights, or chart labels that look different from chart to chart, across slides of the same type — compare slides with each other, not only each slide with itself
- A word or number broken across two lines — a word split mid-word, or a figure separated from its unit ("26" on one line, "M" on the next)
- Leftover placeholder content

## Converting to Images

Convert presentations to individual slide images for visual inspection:

```bash
python scripts/office/soffice.py --headless --convert-to pdf output.pptx
rm -f slide-*.jpg
pdftoppm -jpeg -r 150 output.pdf slide
ls -1 "$PWD"/slide-*.jpg
```

**Pass the absolute paths printed above directly to the view tool.** The `rm` clears stale images from prior runs. `pdftoppm` zero-pads based on page count: `slide-1.jpg` for decks under 10 pages, `slide-01.jpg` for 10-99, `slide-001.jpg` for 100+.
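
If a script needs one slide's image, the padding rule can be computed instead of guessed. A minimal sketch; the name `slideImage` is hypothetical and the `slide` prefix matches the command above.

```javascript
// Hypothetical helper: pad the page number to as many digits as the page count has.
function slideImage(page, pageCount, prefix = "slide") {
  const digits = String(pageCount).length;
  return `${prefix}-${String(page).padStart(digits, "0")}.jpg`;
}
```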

**After fixes, rerun all four commands above** — the PDF must be regenerated from the edited `.pptx` before `pdftoppm` can reflect your changes.

## Dependencies

`pptxgenjs` (npm, preinstalled — install only if `require('pptxgenjs')` fails) · `python-pptx`, `Pillow`, `defusedxml`, `lxml` (pip — slide_text, thumbnail, clean, validate) · LibreOffice (`soffice`, auto-configured for sandboxed environments via `scripts/office/soffice.py`) · `pdftoppm` (Poppler)
